Set up and govern Cowork
Everything your rollout team needs to set up, govern, and launch Cowork.
Plan your rollout
Setup checklist
Get the fundamentals in place so your team can start using Cowork.
Train your team
Establish a champion program
Recruit and equip department champions to drive adoption from inside each team.
Design an enablement program
Sequence training, office hours, and self-serve resources for each cohort.
Share Anthropic courses
Self-paced courses your team can take on their own time. Send the catalog with your launch announcement so everyone has a place to keep learning.
Explore AI Fluency behaviors
The 4 Ds (Delegation, Description, Discernment, and Diligence) describe what fluent Cowork use looks like, so you can coach toward it.
Learn more
Reference
- Deploy Claude for Mac (Help Center)
- Deploy Claude for Windows (Help Center)
- Restrict access with IP allowlisting (Help Center)
- Enforce tenant restrictions (Help Center)
- Manage group spend limits (Help Center)
- Cowork monitoring reference (Guide)
- Set organization instructions (Help Center)
- Cowork on third-party platforms (Guide)
- Set up and manage the new unified Claude experience for your Enterprise organization (Help Center)
- Claude Cowork and unified Claude security best practices (Guide)
- Claude Cowork Desktop Security Architecture (Guide)
- Claude Cowork Security Overview (Third-party platforms) (Guide)
- Claude for Excel, PowerPoint, Word: Architecture Overview (Anthropic first party) (Guide)
- Claude for Excel, PowerPoint, Word: Architecture Overview (Third party platforms) (Guide)
- How a $2 billion venture fund made Claude Cowork its shared firm infrastructure (Guide)
- How Jamf reached 89% active usage in eight weeks with Claude Enterprise in AWS Marketplace (Guide)
- How Zapier's marketing and engineering teams use Claude Cowork to delegate real work (Guide)
- HubSpot product and marketing leaders on scaling Claude Cowork (Guide)